# Corporate Counsel Plugin

In-house corporate counsel workflows across four practice areas: M&A deals, board and corporate secretary, public company governance, and entity management. Activate only the modules that apply to your role. The cold-start interview is modular — it asks targeted questions per active area and writes only the relevant sections to your practice profile.

**Every output is a draft for attorney review (cited, flagged, and gated), not a legal conclusion.** The plugin does the work: reads the documents, applies your playbook, finds the issues, drafts the memo. A lawyer reviews, verifies, and decides. Citations are tagged by source so you know which ones came from a research tool and which ones need checking. Privilege markers are applied conservatively so nothing is waived by accident. Consequential actions (filing, sending, executing) are gated behind explicit confirmation.

## Who this is for

| Role | Active modules |
|---|---|
| **In-house M&A counsel** | M&A |
| **Corporate / assistant secretary** | Board & Secretary |
| **GC at a public company** | M&A + Public Company + Board & Secretary |
| **GC at a private company** | M&A + Board & Secretary + Entity Management |
| **Legal ops / solo GC** | Whichever apply — mix and match |

## First run

```
/corporate-legal:cold-start-interview
```

Walks through module selection, then a short targeted interview for each active area. Writes a modular `~/.claude/plugins/config/claude-for-legal/corporate-legal/CLAUDE.md` with only the relevant sections. Your configuration is stored at that path and survives plugin updates.
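
A minimal sketch of what "only the relevant sections" means in practice. The module keys mirror the `--module` values; the `render_profile` helper, the heading layout, and the sample answers are assumptions for illustration, not the plugin's actual template.

```python
# Keys mirror the --module values; titles mirror the module names.
MODULE_TITLES = {
    "m&a": "M&A",
    "board": "Board & Secretary",
    "public": "Public Company",
    "entities": "Entity Management",
}


def render_profile(answers: dict[str, dict[str, str]]) -> str:
    """Hypothetical helper: one markdown section per interviewed module."""
    lines = ["# Practice profile"]  # assumed heading layout
    for key, title in MODULE_TITLES.items():
        if key not in answers:
            continue  # inactive module: no section is written
        lines += ["", f"## {title}"]
        lines += [f"- {q}: {a}" for q, a in answers[key].items()]
    return "\n".join(lines) + "\n"


# Illustrative answers for a user who activated two modules.
profile = render_profile({
    "m&a": {"Side": "buy-side"},
    "entities": {"Tracker format": "YAML"},
})
print(profile)
```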

Per-deal setup (M&A module only):

```
/corporate-legal:cold-start-interview --new-deal
```

## Commands

| Command | What it does |
|---|---|
| `/corporate-legal:cold-start-interview` | Modular cold-start interview; also accepts `--new-deal` (per-deal setup) or `--module [m&a \| board \| public \| entities]` |
| `/corporate-legal:diligence-issue-extraction [folder]` | Read virtual data room (VDR) docs, extract issues in house format |
| `/corporate-legal:tabular-review` | Tabular review — one row per document, one column per data point, every cell cited to source, Excel output |
| `/corporate-legal:material-contract-schedule` | Material contracts disclosure schedule from diligence findings |
| `/corporate-legal:closing-checklist` | Closing checklist — what's blocking, critical path |
| `/corporate-legal:written-consent` | Unanimous written consent — precedent-matched draft + signatory tracker |
| `/corporate-legal:entity-compliance` | Entity compliance tracker — init, report, update, audit, export |
| `/corporate-legal:integration-management` | Post-closing integration workplan, consents tracker, contract assignment, status reports |
| `/corporate-legal:matter-workspace` | Manage matter workspaces (multi-client private practice only) — new, list, switch, close, none |
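
The tabular-review shape (one row per document, one typed column per data point, a citation on every cell) can be sketched as follows. The column names, the `Cell` and `to_csv` helpers, the inline `[cite]` format, and the sample contract are all hypothetical, and CSV stands in for the Excel output.

```python
import csv
import io
from dataclasses import dataclass


@dataclass(frozen=True)
class Cell:
    """Hypothetical cell: an extracted value plus where it came from."""
    value: object
    cite: str


# Assumed column schema: column name -> expected type.
SCHEMA = {"counterparty": str, "annual_value": int, "change_of_control": bool}


def to_csv(rows: dict[str, dict[str, Cell]]) -> str:
    """Hypothetical helper: reject mistyped or uncited cells, then emit CSV."""
    out = io.StringIO()
    writer = csv.writer(out, lineterminator="\n")
    writer.writerow(["document", *SCHEMA])
    for doc, cells in rows.items():
        row = [doc]
        for column, kind in SCHEMA.items():
            cell = cells[column]
            if type(cell.value) is not kind:
                raise TypeError(f"{doc}: {column} must be {kind.__name__}")
            if not cell.cite:
                raise ValueError(f"{doc}: {column} has no citation")
            row.append(f"{cell.value} [{cell.cite}]")
        writer.writerow(row)
    return out.getvalue()


# Illustrative document and values.
table = to_csv({"msa.pdf": {
    "counterparty": Cell("Example Co", "p. 1"),
    "annual_value": Cell(250000, "s. 4.1"),
    "change_of_control": Cell(True, "s. 12.2"),
}})
print(table)
```

Rejecting an uncited cell outright keeps every value in the table traceable to a page or section the reviewer can open.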

## Prerequisites

Several features reference Slack, Google Drive, SharePoint, Box, Intralinks, or Datasite integrations. These require MCP servers configured in your environment — they are **not bundled with the plugin**. Without them, the plugin falls back to file output (drafts written locally rather than posted to a channel, tracker files written to disk rather than read from a connected repository).

Configure MCP servers in `.mcp.json` at the repo or user level. Skills and agents detect which servers are available at runtime and adjust their behavior accordingly.
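
A minimal sketch of the fallback decision, assuming servers are listed under an `mcpServers` key and that the Slack server is named `slack`. Both helpers are hypothetical, and reading config files is a stand-in for however the skills actually detect availability at runtime.

```python
import json
import tempfile
from pathlib import Path


def configured_servers(paths: list[Path]) -> set[str]:
    """Hypothetical helper: collect server names from existing config files."""
    names: set[str] = set()
    for path in paths:
        if path.is_file():
            # Assumption: servers live under an "mcpServers" key.
            names |= set(json.loads(path.read_text()).get("mcpServers", {}))
    return names


def draft_destination(servers: set[str]) -> str:
    """Hypothetical helper: post to a channel if possible, else write a file."""
    return "slack" if "slack" in servers else "file"  # "slack" is an assumed name


with tempfile.TemporaryDirectory() as tmp:
    config = Path(tmp) / ".mcp.json"
    without_config = draft_destination(configured_servers([config]))
    config.write_text(json.dumps({"mcpServers": {"slack": {}}}))
    with_config = draft_destination(configured_servers([config]))

print(without_config, with_config)  # file slack
```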

## Skills

| Skill | Module | Purpose |
|---|---|---|
| **cold-start-interview** | All | Modular interview — activates only relevant sections |
| **diligence-issue-extraction** | M&A | VDR docs → issues in house format, by category |
| **tabular-review** | M&A | Review a document set against a typed column schema; cited cells; `.xlsx` / `.csv` / markdown output; feeds material-contract-schedule |
| **deal-team-summary** | M&A | Tiered briefs: exec / deal lead / working team |
| **material-contract-schedule** | M&A | Disclosure schedule per purchase agreement definition |
| **closing-checklist** | M&A | Self-updating checklist; ingests items from diligence findings and disclosure schedule builds |
| **ai-tool-handoff** | M&A | Luminance/Kira integration — bulk extraction + QA layer |
| **board-minutes** | Board & Secretary | Calendar-detected meetings → draft minutes in house format |
| **written-consent** | Board & Secretary | Unanimous written consents with precedent search from consents repository; scope warning for major one-off actions |
| **entity-compliance** | Entity Management | Compliance calendar tracker (YAML); filing deadlines by entity and state; health audit; CT Corp report ingestion; CSV export |
| **integration-management** | M&A | Post-closing integration tracker; phased workplan (Day 1/30/90/180); Required Consents tracker with purchase agreement deadlines; contract assignment at scale (repository or manual list); weekly status reports |
| **matter-workspace** | Multi-client private practice only | Create, list, switch, and close matter workspaces for multi-client practices; isolates each client/matter so context does not leak across them |

*Public Company skills are coming in the next release.*
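
To show how the integration-management consent deadlines map onto dates, here is a sketch that uses the `counterparty`, `pa_deadline`, and `status` fields from the tracker's consent entries. The helper name, counterparties, and dates are illustrative; the deadlines themselves come from the purchase agreement.

```python
from datetime import date


def overdue_consents(consents: list[dict], today: date) -> list[str]:
    """Hypothetical helper: consents not yet obtained and past their deadline."""
    return [
        c["counterparty"]
        for c in consents
        if c["status"] != "obtained" and c["pa_deadline"] < today
    ]


# Illustrative consent records.
consents = [
    {"counterparty": "Landlord A", "pa_deadline": date(2025, 3, 31), "status": "outreach_sent"},
    {"counterparty": "Vendor B", "pa_deadline": date(2025, 3, 20), "status": "obtained"},
    {"counterparty": "Licensor C", "pa_deadline": date(2025, 5, 15), "status": "not_started"},
]
today = date(2025, 4, 1)
late = overdue_consents(consents, today=today)
print(today, late)  # 2025-04-01 ['Landlord A']
```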

## Interactive commands vs. scheduled agents

The commands above run when you invoke them, while you're working a matter. The agent below runs on a schedule and tracks what moves while you're not looking:

| Agent | Module | What it watches | Default cadence |
|---|---|---|---|
| **dataroom-watcher** | M&A | VDR for new document uploads; flags uploads that match high-priority categories; runs closing checklist status | Weekly |
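
One way to picture the upload check in a weekly run: compare the current VDR listing with the previous one and flag new documents in high-priority categories. This is a sketch; the path-to-category listing format and the `new_uploads` helper are assumptions, not the agent's actual logic.

```python
# High-priority categories: Material Contracts, Litigation, IP.
HIGH_PRIORITY = {"material contracts", "litigation", "ip"}


def new_uploads(previous: set[str], current: dict[str, str]) -> list[tuple[str, bool]]:
    """Hypothetical helper: (path, flagged) for each path not seen last run."""
    return [
        (path, category in HIGH_PRIORITY)
        for path, category in sorted(current.items())
        if path not in previous
    ]


# Illustrative listings: last run's paths, then this run's path -> category map.
last_run = {"corp/charter.pdf"}
this_run = {
    "corp/charter.pdf": "corporate",
    "hr/handbook.pdf": "employment",
    "lit/complaint.pdf": "litigation",
}
uploads = new_uploads(last_run, this_run)
print(uploads)  # [('hr/handbook.pdf', False), ('lit/complaint.pdf', True)]
```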

## Integrations

**Connect a research tool first — the citation guardrails depend on it.** Without one, every cite is tagged `[verify]` and the reviewer note above each deliverable records that sources weren't verified. Skills work either way; a research tool (CourtListener) just shifts verification work off your plate.
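
A minimal sketch of that tagging rule. The `[verify]` tag and the reviewer note's Sources wording come from the plugin's described behavior; the helper names and the placeholder cites are illustrative.

```python
def tag_cite(cite: str) -> str:
    """Hypothetical helper: with no research tool, every cite gets [verify]."""
    return f"{cite} [verify]"


def reviewer_note(connected: bool) -> str:
    """Hypothetical helper: the Sources line of the reviewer note."""
    if connected:
        return "Sources: Research connector: CourtListener ✓ verified"
    return "Sources: not connected — cites from training knowledge, verify before relying"


# Placeholder cites, not real authorities.
tagged = [tag_cite("Cite A"), tag_cite("Cite B")]
note = reviewer_note(connected=False)
print(tagged)  # ['Cite A [verify]', 'Cite B [verify]']
print(note)  # Sources: not connected — cites from training knowledge, verify before relying
```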

Ships with support for the following (each still needs its MCP server configured; see Prerequisites):

- **Slack** — search messages, read channels, find discussions (general bucket)
- **Google Drive** — search, read, and fetch documents (general bucket)
- **Box** — data room and document management

Intralinks, Datasite, and other VDR connectors can be added to `.mcp.json` when partner URLs are available.
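
A sketch of adding such an entry without disturbing existing ones, assuming the `mcpServers` layout with an HTTP `type` and `url` per server. The server names, URLs, and `add_connector` helper are placeholders; substitute the partner URL once you have it.

```python
import json


def add_connector(config_text: str, name: str, url: str) -> str:
    """Hypothetical helper: return .mcp.json text with one more server entry."""
    config = json.loads(config_text)
    servers = config.setdefault("mcpServers", {})  # assumed top-level key
    if name in servers:
        raise ValueError(f"{name} is already configured")
    servers[name] = {"type": "http", "url": url}  # assumed entry shape
    return json.dumps(config, indent=2)


# Placeholder names and URLs, not real endpoints.
existing = '{"mcpServers": {"box": {"type": "http", "url": "https://box.example.com/mcp"}}}'
updated = add_connector(existing, "datasite", "https://vdr.example.com/mcp")
print(updated)
```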

## How it learns

Your practice profile at `~/.claude/plugins/config/claude-for-legal/corporate-legal/CLAUDE.md` isn't static — it improves as you use the plugin. Skills tell you when an output used a default you should tune. You can re-run setup, edit the file directly, or tell a skill to record a new position.

## M&A notes

- Issue extraction applies materiality thresholds: if the threshold is the top N documents by value, it reads only those, not every document.
- Buy-side and sell-side are both supported. The practice profile captures which side applies to the current deal; skills adjust posture accordingly.
- AI tool handoff (Luminance/Kira) is optional. If `~/.claude/plugins/config/claude-for-legal/corporate-legal/CLAUDE.md` says no tool is in use, all extraction runs through the direct skill.
- The closing checklist initializes from the purchase agreement, then self-updates as diligence surfaces required consents.
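
The materiality cut and the self-updating checklist fit together roughly as sketched here. The record fields, helper names, and sample contracts are assumptions for illustration, not the skills' actual data model.

```python
def material_set(contracts: list[dict], top_n: int) -> list[dict]:
    """Hypothetical helper: keep only the top N contracts by value."""
    return sorted(contracts, key=lambda c: c["value"], reverse=True)[:top_n]


def update_checklist(checklist: list[tuple[str, str]], reviewed: list[dict]) -> list[tuple[str, str]]:
    """Hypothetical helper: append each newly surfaced consent exactly once."""
    updated = list(checklist)
    for contract in reviewed:
        item = (contract["counterparty"], "consent")  # de-dupe on counterparty + action type
        if contract["needs_consent"] and item not in updated:
            updated.append(item)
    return updated


# Illustrative records; field names are assumptions.
contracts = [
    {"name": "Supply MSA", "counterparty": "Supplier A", "value": 900_000, "needs_consent": True},
    {"name": "Office lease", "counterparty": "Landlord B", "value": 400_000, "needs_consent": False},
    {"name": "Small license", "counterparty": "Licensor C", "value": 10_000, "needs_consent": True},
]
seed = [("Target", "officer certificate")]  # stands in for items from the purchase agreement
checklist = update_checklist(seed, material_set(contracts, top_n=2))
print(checklist)  # [('Target', 'officer certificate'), ('Supplier A', 'consent')]
```

In this sketch the small license falls below the threshold, so its consent never reaches the checklist, which is one reason to set the threshold deliberately.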
